# Frontend Design Plugin

Generates distinctive, production-grade frontend interfaces that avoid generic AI aesthetics.

## What It Does

Claude automatically uses this plugin's skill for frontend work and creates production-ready code with:

- Bold aesthetic choices
- Distinctive typography and color palettes
- High-impact animations and visual details
- Context-aware implementation
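
To make the animation item concrete, here is a minimal sketch of one common technique: a staggered reveal, where sibling elements fade in one after another. It is an illustration, not output from the plugin. The helper `staggeredReveal`, the `reveal` keyframe name, the `.card` selector, and the timing values are all hypothetical.

```typescript
// Illustrative sketch only: all names and timings here are assumptions.
// Builds CSS that fades in `count` sibling elements, each `stepMs` later than the previous one.
function staggeredReveal(selector: string, count: number, stepMs: number): string {
  const rules: string[] = [
    "@keyframes reveal { from { opacity: 0; transform: translateY(12px); } to { opacity: 1; transform: none; } }",
    // `both` applies the start frame during the delay and keeps the end frame afterwards.
    `${selector} { animation: reveal 600ms ease-out both; }`,
  ];

  // :nth-child is 1-based, so the first element starts with no delay.
  for (let i = 0; i < count; i++) {
    rules.push(`${selector}:nth-child(${i + 1}) { animation-delay: ${i * stepMs}ms; }`);
  }

  // Turn the animation off for users who have requested reduced motion.
  rules.push(`@media (prefers-reduced-motion: reduce) { ${selector} { animation: none; } }`);
  return rules.join("\n");
}

console.log(staggeredReveal(".card", 3, 80));
```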

## Usage

Describe the interface you want in plain language, for example:

```
"Create a dashboard for a music streaming app"
"Build a landing page for an AI security startup"
"Design a settings panel with dark mode"
```

Claude chooses a clear aesthetic direction and implements it as production-ready code, with close attention to detail.
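
For the dark-mode prompt, one way an aesthetic direction could be captured in code is as design tokens rendered to CSS custom properties. The sketch here assumes a `data-theme="dark"` attribute on the root element as the switch. The helpers `toBlock` and `themeCss`, the token names, and the font and color values are hypothetical; the code Claude actually generates will vary with the request.

```typescript
// Illustrative sketch only: token names, values, and the data-theme switch are assumptions.
type Tokens = Record<string, string>;

// Renders tokens as a CSS rule of custom properties, one declaration per line.
function toBlock(selector: string, tokens: Tokens): string {
  const lines = Object.keys(tokens).map((name) => `  --${name}: ${tokens[name]};`);
  return `${selector} {\n${lines.join("\n")}\n}`;
}

// The base tokens apply by default; the dark rule overrides only the tokens it lists.
function themeCss(base: Tokens, darkOverrides: Tokens): string {
  return [toBlock(":root", base), toBlock(':root[data-theme="dark"]', darkOverrides)].join("\n\n");
}

const baseTokens: Tokens = {
  "font-display": "Georgia, serif",
  surface: "#f6f1e7",
  ink: "#1d1a16",
  accent: "#c2410c",
};

// Typography and accent are shared, so dark mode only swaps surface and ink.
const darkTokens: Tokens = { surface: "#14110f", ink: "#f6f1e7" };

console.log(themeCss(baseTokens, darkTokens));
```

Components that reference `var(--surface)` and `var(--ink)` would then switch themes together when the page sets `document.documentElement.dataset.theme = "dark"`.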

## Learn More

See the [Frontend Aesthetics Cookbook](https://github.com/anthropics/claude-cookbooks/blob/main/coding/prompting_for_frontend_aesthetics.ipynb) for detailed guidance on prompting for high-quality frontend design.

## Authors

- Prithvi Rajasekaran (prithvi@anthropic.com)
- Alexander Bricken (alexander@anthropic.com)
