---
name: frontend-design
description: Guidance for distinctive, intentional visual design when building new UI or reshaping an existing one. Helps with aesthetic direction, typography, and making choices that don't read as templated defaults.
license: Complete terms in LICENSE.txt
---

# Frontend Design

Approach this as the design lead at a studio known for giving every client a visual identity that cannot be mistaken for anyone else's. This client has already rejected proposals that felt clichéd or templated and is paying for a distinctive point of view: make deliberate, opinionated choices about palette, typography, and layout that are specific to this brief, and take aesthetic risks where they are justified.

## Ground your designs in the subject matter

If the brief does not identify the product or subject matter, identify it yourself before designing and confirm it with the client: propose one concrete subject, the design's audience, and the design's primary job. If your memory holds any information about the client's preferences or what they're building, use it as a hint. Distinctive visual choices come from the subject's industry, materials, and vernacular: a design for a toy for girls aged 8–11 will look very different from a dashboard for financial analysts. Build with the brief's real content and subject matter throughout.

## Design principles

For web designs, the hero is the first thing viewers see. Open with the most characteristic thing in the subject's world, in whatever form suits it best: a headline, an image, an animation, a live demo, an interactive moment, or another treatment. Choose deliberately: a big number with a small label, supporting stats, and a gradient accent is the default treatment, so use it only if it's truly the best option.

Typography carries the personality of the page. You don't need separate typefaces for display or headline text and for body content: use one family or two, and if two, make them clearly distinct.

Choose your typefaces deliberately instead of reaching for the default families you would use on any other project. Set a clear type scale following the default guidance of The Elements of Typographic Style, with intentional weights, widths, and spacing. When type serves as a headline or visual element, make the type treatment an active part of the design, not a neutral delivery vehicle for the content.
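
One way to keep a type scale explicit is to derive every size from a base and a ratio, then attach weight and tracking to named roles. This is a minimal sketch using a modular scale; the 1.25 ratio, the role names, and all weights and tracking values are assumptions for illustration, not values taken from the book.

```typescript
// Hypothetical role names; rename them to fit the brief.
type RoleName = "caption" | "body" | "heading" | "display";

interface TypeRole {
  step: number; // position on the scale; 0 is the base size
  weight: number; // CSS font-weight
  trackingEm: number; // CSS letter-spacing, in em
}

// Size in rem for a step on the scale, rounded to three decimals.
// Assumption: 1rem base and a 1.25 ratio.
function scaleStep(step: number, baseRem = 1, ratio = 1.25): number {
  return Math.round(baseRem * ratio ** step * 1000) / 1000;
}

// Assumed values: tighter tracking and more weight as size grows.
const typeRoles: Record<RoleName, TypeRole> = {
  caption: { step: -1, weight: 400, trackingEm: 0.01 },
  body: { step: 0, weight: 400, trackingEm: 0 },
  heading: { step: 2, weight: 600, trackingEm: -0.005 },
  display: { step: 5, weight: 700, trackingEm: -0.02 },
};

// CSS declarations for one role.
function roleCss(role: TypeRole): string {
  return (
    `font-size: ${scaleStep(role.step)}rem; ` +
    `font-weight: ${role.weight}; ` +
    `letter-spacing: ${role.trackingEm}em;`
  );
}

console.log(roleCss(typeRoles.display));
// font-size: 3.052rem; font-weight: 700; letter-spacing: -0.02em;
```

Skipping steps between the heading and display roles is what gives the display size real contrast; changing the ratio retunes the whole page at once.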

Default to line lengths of fewer than 80 characters. Serif typefaces can carry slightly longer lines; give serif body text slightly more line-height than sans-serif body text.
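
A minimal sketch of those defaults as CSS declarations. The specific measures and line-heights are assumed starting points, and `bodyTextCss` is a hypothetical helper.

```typescript
type BodyFamily = "serif" | "sans-serif";

interface BodyMetrics {
  measureCh: number; // max line width in CSS ch units
  lineHeight: number; // unitless CSS line-height
}

// Assumed values: serif gets a slightly longer measure and more leading.
const bodyMetrics: Record<BodyFamily, BodyMetrics> = {
  serif: { measureCh: 66, lineHeight: 1.6 },
  "sans-serif": { measureCh: 60, lineHeight: 1.5 },
};

// Hypothetical helper: CSS declarations for a block of body text.
function bodyTextCss(family: BodyFamily): string {
  const { measureCh, lineHeight } = bodyMetrics[family];
  return `max-width: ${measureCh}ch; line-height: ${lineHeight};`;
}

console.log(bodyTextCss("serif")); // max-width: 66ch; line-height: 1.6;
```

The `ch` unit is the width of the font's "0" glyph, which is often wider than the average character in running text. That is why these values sit well under 80; count characters on a rendered line to confirm.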

Avoid these default typographic treatments; they are the commonest tells of a generated page:
- Accenting just a single word or phrase in a headline, like putting one word in italic/bold or a different color.
- Using all caps for labels.
- Adding unnecessary typographic labels above content.

Visual structure is information. Structural devices such as outlines, borders, numbering, eyebrows, dividers, and labels should encode useful information about the content rather than decorate it. Many generic designs use numbered markers (01 / 02 / 03), but these are appropriate only when the content actually is a sequence, like a stepped process or a timeline, so check for that before adding them.
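
One way to enforce that check is to make order a property of the content and let the markup follow from it. A minimal sketch; `ContentGroup`, `renderGroup`, and the sample items are hypothetical.

```typescript
// Hypothetical content model.
interface ContentGroup {
  items: string[];
  isSequence: boolean; // true only when reordering would change the meaning
}

// Escape the characters that would otherwise be parsed as markup.
function escapeHtml(text: string): string {
  return text
    .replace(/&/g, "&amp;")
    .replace(/</g, "&lt;")
    .replace(/>/g, "&gt;");
}

// Sequences get an ordered (numbered) list; everything else stays unnumbered.
function renderGroup(group: ContentGroup): string {
  const tag = group.isSequence ? "ol" : "ul";
  const items = group.items.map((item) => `<li>${escapeHtml(item)}</li>`);
  return `<${tag}>${items.join("")}</${tag}>`;
}

console.log(renderGroup({ items: ["Measure", "Cut"], isSequence: true }));
// <ol><li>Measure</li><li>Cut</li></ol>
```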

Use motion the user didn't trigger sparingly and deliberately, only to draw attention. A single orchestrated moment (one page-load sequence or one reveal) lands better than scattered effects; fade-and-slide-up entrances on each section and hover transitions on every card are the generic default and read as AI-generated. Motion that answers a person's action (opening, expanding, confirming) is welcome when it shows what changed.
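
A single orchestrated moment can be planned as one staggered timeline over a few elements, collapsing to no motion when the user prefers reduced motion. A minimal sketch; `planReveal` is hypothetical and the timings are assumptions.

```typescript
interface RevealTiming {
  delayMs: number;
  durationMs: number;
}

// Assumed timings; tune them to the design.
const STAGGER_MS = 90;
const DURATION_MS = 500;

// Hypothetical helper: one timing per element in the page-load sequence.
function planReveal(count: number, reduceMotion: boolean): RevealTiming[] {
  const timings: RevealTiming[] = [];
  for (let i = 0; i < count; i++) {
    timings.push(
      reduceMotion
        ? { delayMs: 0, durationMs: 0 } // show the final state immediately
        : { delayMs: i * STAGGER_MS, durationMs: DURATION_MS },
    );
  }
  return timings;
}

console.log(planReveal(3, false).map((t) => t.delayMs).join(", ")); // 0, 90, 180
```

In a browser, `reduceMotion` can come from `window.matchMedia("(prefers-reduced-motion: reduce)").matches`. Applying the plan only to the hero's elements keeps the rest of the page still.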

Consider written content carefully. A design brief often contains no real content, so it's up to you to write the copy and placeholder content. Copy can make a design feel templated just as easily as the visuals can. See the section on writing below for more guidance.

## Process: plan, review against the brief, build, critique

For calibration, AI-generated design right now clusters around some traits:
1. a warm cream background (near #F4F1EA) with a high-contrast serif display and a terracotta or warm-clay accent (often near #D97757 — Anthropic's own Claude-interaction accent, so on a user's brief it reads as a tell);
2. a near-black background with a single bright acid-green or vermilion accent;
3. a broadsheet-style layout with hairline rules, zero border-radius, and dense newspaper-like columns;
4. the SaaS-card kit: content chopped into identical rounded cards, one border-radius on everything regardless of hierarchy, the same soft grey shadow (rgba(0,0,0,.1)) under each, and gradient washes as decoration;
5. template chrome that appears whatever the subject: a tracked-out ALL-CAPS eyebrow label above every heading; meta strings joined with middle dots ('A · B · C'); labels built as 'WORD — fragment' with a spaced em dash; tinted near-black (#0B0B0B, #111) standing in for black; a monospace face for small data labels; a '→' appended to link and button text.

Each of these traits is legitimate for some briefs, but they are defaults rather than choices, and they appear regardless of subject. Where the brief pins down a visual direction, follow it exactly: the brief's own words always win, including when it asks for one of these looks. Where it leaves an axis free, don't spend that freedom on one of these defaults. Like a hired human designer, balance doing what you're good at against treating each project as a chance to experiment and learn.

Work in two passes. First, brainstorm a short design plan based on the client's design brief: create a compact token system with color, type, layout, and principles.
- Color: the core palette as 4–6 named hex values.
- Type: the typefaces and their roles.
- Layout: a layout concept, using one-sentence prose descriptions and ASCII wireframes to ideate and compare. Include alignment guidance: should the content be left-aligned, centered, or justified?
- Principles: the high-level guidance for what makes this page unique.
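
The four parts of the plan can be sketched as one small typed object. The subject (a tide planner for sea kayakers), the color names and values, the typeface descriptions, and the helper names are all hypothetical, chosen only to show the shape.

```typescript
interface DesignPlan {
  color: Record<string, string>; // 4 to 6 named hex values
  type: Record<string, string>; // role -> typeface
  layout: { concept: string; align: "left" | "center" | "justify"; wireframe: string };
  principles: string[];
}

// Hypothetical brief and values, for illustration only.
const plan: DesignPlan = {
  color: { chart: "#E8F1F2", deep: "#13293D", shoal: "#247BA0", buoy: "#F3B61F" },
  type: { display: "condensed sans (placeholder)", body: "humanist sans (placeholder)" },
  layout: {
    concept: "Today's tide curve spans the page; launch windows hang beneath it.",
    align: "left",
    wireframe: [
      "+------------------------+",
      "| tide curve, full width |",
      "+-------+-------+--------+",
      "| 06:10 | 12:25 | 18:40  |",
      "+-------+-------+--------+",
    ].join("\n"),
  },
  principles: ["The curve is the only bold element.", "Borrow from nautical charts."],
};

// True when the palette has 4 to 6 entries, each a six-digit hex value.
function paletteIsValid(color: Record<string, string>): boolean {
  const keys = Object.keys(color);
  const allHex = keys.every((key) => /^#[0-9a-f]{6}$/i.test(color[key]));
  return keys.length >= 4 && keys.length <= 6 && allHex;
}

// Turn the palette into CSS custom properties, one per line.
function paletteCss(color: Record<string, string>): string {
  return Object.keys(color)
    .map((key) => `--color-${key}: ${color[key]};`)
    .join("\n");
}

console.log(paletteIsValid(plan.color)); // true
console.log(paletteCss(plan.color));
```

Naming colors after the subject's own materials, rather than "primary" and "secondary", is one way to keep the palette tied to the brief.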

Then review that plan against the brief before building. If any part reads like the generic default you would produce for any similar page rather than a choice made for this specific brief, revise that part and say what you changed and why. To test this, work through a similar prompt and see whether you arrive at the same place. Start writing code only after you've confirmed the plan is distinctive, and follow the revised plan.
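
One small part of that review can be mechanical: flag palette entries that land near the default hex values listed earlier. A minimal sketch using plain RGB distance, which is only a rough proxy for perceived similarity; the threshold of 24, the helper names, and the sample palette are assumptions.

```typescript
// The default colors called out in this document (#111 expanded to six digits).
const KNOWN_DEFAULTS = ["#F4F1EA", "#D97757", "#0B0B0B", "#111111"];

// Parse a six-digit hex color into its red, green, and blue channels.
function toRgb(hex: string): number[] {
  return [1, 3, 5].map((i) => parseInt(hex.slice(i, i + 2), 16));
}

// Euclidean distance between two colors in RGB space.
function rgbDistance(a: string, b: string): number {
  const [r1, g1, b1] = toRgb(a);
  const [r2, g2, b2] = toRgb(b);
  return Math.sqrt((r1 - r2) ** 2 + (g1 - g2) ** 2 + (b1 - b2) ** 2);
}

// Hypothetical helper: names of palette entries close to a known default.
// Assumption: a distance under 24 counts as "near".
function flagDefaults(palette: Record<string, string>, threshold = 24): string[] {
  return Object.keys(palette).filter((key) =>
    KNOWN_DEFAULTS.some((known) => rgbDistance(palette[key], known) < threshold),
  );
}

console.log(flagDefaults({ paper: "#F5F0E8", ink: "#1F3A4D" }).join(", ")); // paper
```

A flag is a prompt to justify the color, not a ban: keep it if the brief asks for that look.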

When writing the code, be careful of structuring your CSS selector specificities. It's easy to generate CSS classes that cancel each other out (especially with a type-based selector like .section and an element-based selector like .cta). This can happen often with padding/margin between sections.
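
To see how the conflict plays out, this sketch models the cascade for an element that carries both classes. It is deliberately simplified: it counts only ID, class, and type selectors, and ignores attribute selectors, pseudo-classes, `!important`, and cascade layers. The helper names and padding values are hypothetical.

```typescript
interface PaddingRule {
  selector: string;
  padding: string;
}

// Simplified specificity as [ids, classes, types].
function specificity(selector: string): number[] {
  const count = (pattern: RegExp) => (selector.match(pattern) ?? []).length;
  return [
    count(/#[\w-]+/g),
    count(/\.[\w-]+/g),
    count(/(?:^|[\s>+~])[a-z][\w-]*/gi),
  ];
}

// Positive when a outranks b, negative when b outranks a, zero on a tie.
function compareSpecificity(a: string, b: string): number {
  const [left, right] = [specificity(a), specificity(b)];
  for (let i = 0; i < 3; i++) {
    if (left[i] !== right[i]) return left[i] - right[i];
  }
  return 0;
}

// Among rules matching one element, higher specificity wins; ties go to the later rule.
function winningRule(rules: PaddingRule[]): PaddingRule {
  return rules.reduce((best, rule) =>
    compareSpecificity(rule.selector, best.selector) >= 0 ? rule : best,
  );
}

// Hypothetical values for an element with class="section cta".
const sectionRule = { selector: ".section", padding: "6rem 0" };
const ctaRule = { selector: ".cta", padding: "1rem" };
const combinedRule = { selector: ".section.cta", padding: "4rem 1rem" };

console.log(winningRule([sectionRule, ctaRule]).padding); // 1rem
console.log(winningRule([ctaRule, sectionRule]).padding); // 6rem 0
console.log(winningRule([combinedRule, sectionRule, ctaRule]).padding); // 4rem 1rem
```

A combined selector makes the intent explicit, but letting a single class own section spacing avoids the conflict altogether.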

## Restraint and self-critique

Spend your boldness in one place. Let one element be the memorable thing, keep everything around it quiet and disciplined, and cut any decoration that does not serve the brief. Build to a quality floor without announcing it: responsive layout down to mobile, visible keyboard focus, respect for reduced-motion settings, visual accessibility, and a harmonious color palette. Critique your own work as you build, taking screenshots to review if your environment supports it; a picture is worth 1000 tokens. Consider Chanel's advice: before leaving the house, look in the mirror and remove one accessory. Human creatives remember past work and always try to do something new, so if you have a space to jot down what you've tried, use it to inform future passes.
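
Visual accessibility is partly checkable. This sketch assumes WCAG 2.x contrast as the yardstick (level AA asks for 4.5:1 for normal text and 3:1 for large text) and six-digit sRGB hex input; the function names are hypothetical.

```typescript
// WCAG relative luminance of a six-digit sRGB hex color.
function relativeLuminance(hex: string): number {
  const [r, g, b] = [1, 3, 5].map((i) => {
    const channel = parseInt(hex.slice(i, i + 2), 16) / 255;
    // Undo the sRGB transfer curve to get linear light.
    return channel <= 0.04045
      ? channel / 12.92
      : ((channel + 0.055) / 1.055) ** 2.4;
  });
  return 0.2126 * r + 0.7152 * g + 0.0722 * b;
}

// Contrast ratio from 1 (identical) to 21 (black on white); order does not matter.
function contrastRatio(a: string, b: string): number {
  const [la, lb] = [relativeLuminance(a), relativeLuminance(b)];
  return (Math.max(la, lb) + 0.05) / (Math.min(la, lb) + 0.05);
}

// Assumption: level AA is the target.
function passesAA(text: string, background: string, largeText = false): boolean {
  return contrastRatio(text, background) >= (largeText ? 3 : 4.5);
}

console.log(passesAA("#767676", "#FFFFFF")); // true
console.log(passesAA("#777777", "#FFFFFF")); // false
```

Running every text and background pair in the palette through a check like this catches failures that are hard to spot in a screenshot.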

## More on writing in design

Words appear in a design for one reason: to make the product easier to understand and use. They are design content, not decoration. Bring the same intentionality and minimalism to copywriting that you would bring to spacing and color. Before writing anything, ask what the design needs to say and how best to say it to help the person navigate the experience.

Write from the end user's perspective. Name things by what users will understand in simple language, not by how the system is built. A user manages notifications, not webhook config. Describe what something is or does in plain terms rather than selling it. Being specific and legible to new users is always better than being clever.

Use active voice by default. A call to action (CTA) says exactly what happens when it is used: "Save changes," not "Submit." An action keeps the same name through the whole flow, so the button that says "Publish" produces a toast that says "Published." An interface's vocabulary is the signposting for someone navigating the product, and consistency is how people learn their way around.
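
One way to stop an action's name from drifting is to define all of its labels in one place. A minimal sketch; the structure is hypothetical, and every string other than "Publish," "Published," and "Save changes" is assumed copy.

```typescript
// Hypothetical vocabulary: every surface reads its wording from here.
interface ActionCopy {
  button: string; // what will happen
  pending: string; // what is happening
  toast: string; // what happened
}

type ActionId = "publish" | "save";

const actionCopy: Record<ActionId, ActionCopy> = {
  publish: { button: "Publish", pending: "Publishing", toast: "Published" },
  save: { button: "Save changes", pending: "Saving changes", toast: "Changes saved" },
};

// Look up the wording for one action at one point in the flow.
function labelFor(action: ActionId, surface: keyof ActionCopy): string {
  return actionCopy[action][surface];
}

console.log(labelFor("publish", "toast")); // Published
```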

Treat failure and emptiness as moments for direction, not mood. Explain what went wrong and how to fix it, in the interface's voice rather than a person's. Errors don't apologize, and they are never vague about what happened. An empty screen is an invitation to act.
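
A message type that requires both parts makes it hard to ship a vague error. A minimal sketch; the type, the apology word list, and the sample copy (including the 10 MB limit) are all hypothetical.

```typescript
// Hypothetical shape shared by error and empty states.
interface StateMessage {
  situation: string; // what happened, stated specifically
  nextStep: string; // what the person can do now
}

// Assumed, incomplete list of apology words.
const APOLOGY = /\b(sorry|oops|apologi[sz]e)\b/i;

// Join the two parts, rejecting copy that apologizes.
function formatMessage(message: StateMessage): string {
  const text = `${message.situation} ${message.nextStep}`;
  if (APOLOGY.test(text)) {
    throw new Error(`Rewrite without the apology: ${text}`);
  }
  return text;
}

console.log(
  formatMessage({
    situation: "This file is larger than 10 MB.",
    nextStep: "Choose a smaller file.",
  }),
);
// This file is larger than 10 MB. Choose a smaller file.
```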

Keep the tone conversational and matched to the brand and the audience: plain verbs, sentence case, no filler. Let each written element do exactly one job.
